# PR checklist
1. `pnpm lint && pnpm test` is green locally.
2. New behaviour has a test that fails without the change.
3. The PR description explains why the change is needed, not just what it does.
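
One way to check item 2 is to put the source files back to their pre-change state and confirm the tests go red. This is a minimal sketch, assuming Git 2.23 or later (for `git restore`) and that the change is already committed. The helper name `fails_without_change` and its arguments are hypothetical, not part of this repo.

```shell
# Hypothetical helper. Usage: fails_without_change BASE TEST_CMD SRC_PATH...
# Returns 0 if TEST_CMD fails without the change, 1 if it still passes,
# and 2 on a setup error. Assumes Git 2.23+ and a committed change.
# The body is a subshell, so its variables and `exit` calls stay local.
fails_without_change() (
  base=$1
  test_cmd=$2
  shift 2

  # Refuse to run if restoring would overwrite uncommitted work.
  if [ -n "$(git status --porcelain -- "$@")" ]; then
    echo "commit or stash changes in these paths first" >&2
    exit 2
  fi

  # Revert only the given source paths; the new tests stay in place.
  git restore --source="$base" --staged --worktree -- "$@" || exit 2

  # A failing test run is the outcome we want here.
  if sh -c "$test_cmd"; then result=1; else result=0; fi

  # Put the change back whatever the test result was.
  git restore --source=HEAD --staged --worktree -- "$@" || exit 2
  exit "$result"
)
```

For example, with a base branch assumed to be `main` and a hypothetical source file: `fails_without_change "$(git merge-base main HEAD)" "pnpm test" src/example.ts`. Pass source paths only, not test files, and read the failure output: a run that fails on a missing import says less than one that fails on the new assertion.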
