---
name: backend-conventions
description: House rules for the backend monorepo — apply them to every change and review.
---

- TypeScript: strict mode, no default exports, and zod validation at every trust boundary.
- Tests live next to the code as `*.test.ts` and run with `pnpm test`.
- Commits follow Conventional Commits; one logical change per PR.
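
A minimal sketch of the TypeScript rule, assuming the trust boundary is an incoming request body. The names `CreateUserBody` and `parseCreateUser` and the schema fields are hypothetical. Input enters as `unknown`, so TypeScript keeps callers from using it until the schema has checked it.

```typescript
import { z } from "zod";

// Hypothetical schema for an untrusted request body.
export const CreateUserBody = z.object({
  name: z.string().min(1),
  age: z.number().int().nonnegative(),
});

// Derive the static type from the schema so the two cannot drift apart.
export type CreateUserBody = z.infer<typeof CreateUserBody>;

// Hypothetical boundary helper, exported by name (no default export).
// Throws a ZodError when the input does not match the schema.
export function parseCreateUser(raw: unknown): CreateUserBody {
  return CreateUserBody.parse(raw);
}
```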

See `CHECKLIST.md` before opening a pull request.
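
To sanity-check commit messages first, here is a rough sketch of the Conventional Commits header shape, `type(scope)!: description`, where the scope and `!` are optional. `CommitHeader` and `parseCommitHeader` are hypothetical names, and the sketch assumes any alphabetic type is allowed.

```typescript
// Hypothetical result type for a parsed commit header.
export interface CommitHeader {
  type: string;
  scope: string | undefined;
  breaking: boolean;
  description: string;
}

// Assumption: any alphabetic type is accepted, in any case.
const HEADER = /^([a-z]+)(?:\(([^()]+)\))?(!)?: (\S.*)$/i;

// Hypothetical helper: parses the first line, or returns null if it does not match.
export function parseCommitHeader(message: string): CommitHeader | null {
  const match = HEADER.exec(message.split("\n", 1)[0] ?? "");
  if (match === null) return null;
  const [, type, scope, bang, description] = match;
  return { type, scope, breaking: bang === "!", description };
}
```

For example, `fix(api): reject empty names` matches and `fixed stuff` does not. Only the header is read, so a `BREAKING CHANGE:` footer is not detected.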
